# Employment Counsel Plugin

In-house employment law workflows: hiring review, termination review, policy drafting, handbook updates, and jurisdiction-aware wage & hour Q&A. Built around a jurisdictional footprint learned at cold-start, so the plugin knows which states and countries you have employees in and what's different about each.

**Every output is a draft for attorney review (cited, flagged, and gated), not a legal conclusion.** The plugin does the work: it reads the documents, applies your playbook, finds the issues, and drafts the memo. A lawyer reviews, verifies, and decides. Citations are tagged by source so you know which ones came from a research tool and which ones need checking. Privilege markers are applied conservatively so privilege isn't waived by accident. Consequential actions (filing, sending, executing) are gated behind explicit confirmation.
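
Source tagging and confirmation gating are easier to picture as code. This is a minimal sketch, not the plugin's implementation: `Source`, `Citation`, `needs_checking`, and `run_action` are hypothetical names, and only the three gated action types come from the description above.

```python
from dataclasses import dataclass
from enum import Enum
from typing import Callable


class Source(Enum):
    """Hypothetical provenance tags for a citation."""
    RESEARCH_TOOL = "research-tool"
    UNVERIFIED = "unverified"


@dataclass(frozen=True)
class Citation:
    """Hypothetical record: the cited text plus where it came from."""
    text: str
    source: Source


# Filing, sending, and executing require explicit confirmation.
GATED_ACTIONS = frozenset({"file", "send", "execute"})


def needs_checking(citations: list[Citation]) -> list[Citation]:
    """Return the citations that did not come from a research tool."""
    return [c for c in citations if c.source is not Source.RESEARCH_TOOL]


def run_action(action: str, perform: Callable[[], None], confirmed: bool = False) -> bool:
    """Run `perform` unless the action is gated and unconfirmed; report whether it ran."""
    if action in GATED_ACTIONS and not confirmed:
        return False
    perform()
    return True
```

Because `confirmed` defaults to `False`, forgetting to ask the reviewer blocks the action instead of letting it through.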

## Who this is for

| Role | Primary workflows |
|---|---|
| **Employment counsel** | Termination review, policy drafting, wage/hour analysis |
| **HR business partners** | Hiring review, handbook questions, first-line wage/hour Q&A |
| **GC** | Escalation recipient for high-risk terminations and reductions in force (RIFs) |

## First run: cold-start

The cold-start interview asks which states and countries you have employees in, reads your handbook and three recent termination memos, and builds a jurisdiction-aware escalation table.

```
/employment-legal:cold-start-interview
```

Your configuration is stored at `~/.claude/plugins/config/claude-for-legal/employment-legal/CLAUDE.md` and survives plugin updates.
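
To show what a jurisdiction-aware escalation table might look like in use, here is a minimal sketch. The `EscalationRule` shape, the jurisdiction codes, the trigger names, and the sample rows are all hypothetical placeholders; your real table is built from your handbook and memos.

```python
from dataclasses import dataclass


@dataclass(frozen=True)
class EscalationRule:
    """Hypothetical row of an escalation table."""
    jurisdiction: str  # "*" matches any jurisdiction in the footprint
    trigger: str
    escalate_to: str


# Placeholder footprint and rows, for illustration only.
FOOTPRINT = {"US-CA", "US-NY"}
TABLE = [
    EscalationRule("*", "rif", "GC"),
    EscalationRule("*", "high-risk-termination", "GC"),
    EscalationRule("*", "hiring-review", "HR business partner"),
    EscalationRule("US-CA", "hiring-review", "Employment counsel"),
]


def route(jurisdiction: str, trigger: str) -> str:
    """Pick a recipient, preferring a jurisdiction-specific row over a wildcard."""
    if jurisdiction not in FOOTPRINT:
        return "Outside counsel"  # new jurisdiction
    for wanted in (jurisdiction, "*"):
        for rule in TABLE:
            if rule.jurisdiction == wanted and rule.trigger == trigger:
                return rule.escalate_to
    return "Employment counsel"  # assumed fallback when no row matches


print(route("US-CA", "hiring-review"))  # Employment counsel
print(route("US-NY", "hiring-review"))  # HR business partner
```

Checking the specific jurisdiction before the wildcard lets one state override a company-wide default without duplicating the rest of the table.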

## Prerequisites

- **Persistent data path.** The leave register, investigation logs, and expansion trackers are written to `~/.claude/plugins/config/claude-for-legal/employment-legal/`, a version-independent path that survives plugin updates. These files contain privileged and sensitive personnel information, so make sure that directory is backed up and access-controlled.
- **Legal research access.** Skills in this plugin intentionally do not store substantive legal rules (salary thresholds, restrictive-covenant enforceability, final-pay timing, release consideration periods, country-specific employment frameworks, etc.). Every jurisdiction-specific rule is researched and cited at the time of review. Make sure the session has access to the research tools you rely on (web search, internal legal research integrations, team reference materials).
- **Outside counsel.** On any close call or new jurisdiction, the plugin produces no country- or jurisdiction-specific legal advice until outside counsel is engaged.
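
One way to cover the backup and access-control prerequisite is sketched here, assuming a POSIX filesystem where owner-only permission bits are meaningful. `restrict_permissions` and `back_up` are hypothetical helpers, not part of the plugin.

```python
import tarfile
from datetime import date
from pathlib import Path


def restrict_permissions(root: Path) -> None:
    """Hypothetical helper: make `root` and its contents owner-only (POSIX assumed)."""
    root.chmod(0o700)
    for path in root.rglob("*"):
        if path.is_symlink():
            continue  # chmod would follow the link and change its target
        path.chmod(0o700 if path.is_dir() else 0o600)


def back_up(root: Path, dest_dir: Path) -> Path:
    """Hypothetical helper: write a dated, owner-only .tar.gz of `root` into `dest_dir`."""
    dest_dir.mkdir(mode=0o700, parents=True, exist_ok=True)
    archive = dest_dir / f"{root.name}-{date.today().isoformat()}.tar.gz"
    # Restrict the file before any personnel data is written to it.
    archive.touch(mode=0o600)
    archive.chmod(0o600)
    with tarfile.open(archive, "w:gz") as tar:
        tar.add(root, arcname=root.name)
    return archive
```

Pass `Path.home() / ".claude/plugins/config/claude-for-legal/employment-legal"` as `root`, and choose a `dest_dir` outside it. The archive is compressed but not encrypted, so the destination needs the same protection as the source.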

## Skills

| Skill | What it does |
|---|---|
| `/employment-legal:cold-start-interview` | Learn your jurisdictional footprint and escalation rules from the handbook and termination memos |
| `/employment-legal:hiring-review` | Review offer letters and restrictive covenants, with a jurisdiction check |
| `/employment-legal:termination-review` | Termination review with high-risk flag detection |
| `/employment-legal:policy-drafting [topic]` | Draft a policy with state supplements where needed |
| `/employment-legal:wage-hour-qa [question]` | Wage/hour or general employment Q&A, jurisdiction-aware |
| `/employment-legal:worker-classification` | Classify a proposed worker engagement and flag misclassification gaps |
| `/employment-legal:expansion-kickoff [country]` | Kick off international expansion planning for a new country |
| `/employment-legal:expansion-update [country]` | Update an in-progress expansion tracker |
| `/employment-legal:investigation-open` | Open a new internal investigation matter |
| `/employment-legal:investigation-add` | Add documents, interview notes, or observations to an open investigation |
| `/employment-legal:investigation-query` | Ask questions against an open investigation log |
| `/employment-legal:investigation-memo` | Draft or update the privileged investigation memo |
| `/employment-legal:investigation-summary` | Draft an audience-specific summary from the investigation memo |
| `/employment-legal:leave-tracker` | Check open leaves for deadline alerts and required decisions |
| `/employment-legal:log-leave` | Add a new leave to the leave register |
| `/employment-legal:matter-workspace` | Manage matter workspaces (multi-client private practice only): new, list, switch, close, none |
| **handbook-updates** | Diff proposed changes against the current handbook and flag the impact on state supplements |

The reference skills `internal-investigation` and `international-expansion` carry the detailed frameworks and templates; the `investigation-*` and `expansion-*` skills above load them as needed.
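
The **handbook-updates** idea (diff the proposal, then flag affected state supplements) can be sketched with the standard library's `difflib`. It assumes the handbook is already split into named sections and that each supplement lists the sections it modifies; those structures, the helper names, and the sample text are hypothetical.

```python
import difflib


def changed_sections(current: dict[str, str], proposed: dict[str, str]) -> dict[str, list[str]]:
    """Hypothetical helper: map each added, removed, or edited section to its unified diff."""
    diffs = {}
    for section in sorted(current.keys() | proposed.keys()):
        lines = list(difflib.unified_diff(
            current.get(section, "").splitlines(),
            proposed.get(section, "").splitlines(),
            fromfile=f"current/{section}",
            tofile=f"proposed/{section}",
            lineterm="",
        ))
        if lines:
            diffs[section] = lines
    return diffs


def supplement_impact(diffs: dict[str, list[str]],
                      supplements: dict[str, set[str]]) -> dict[str, list[str]]:
    """Hypothetical helper: list, per state, the changed sections its supplement modifies."""
    changed = set(diffs)
    return {state: sorted(sections & changed)
            for state, sections in supplements.items() if sections & changed}


# Placeholder data, for illustration only.
current = {"pto": "Old PTO text.", "conduct": "Conduct text."}
proposed = {"pto": "New PTO text.", "conduct": "Conduct text."}
supplements = {"CA": {"pto"}, "NY": {"conduct"}}

print(supplement_impact(changed_sections(current, proposed), supplements))  # {'CA': ['pto']}
```

A textual diff only finds where to look; whether a supplement actually needs revising is still a call for the reviewing attorney.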

## Interactive skills vs. scheduled agents

The skills above run when you invoke them, while you're working a matter. The agent below runs on a schedule, to catch what moves while you're not looking:

| Agent | What it watches | Default cadence |
|---|---|---|
| **leave-tracker** | Open leaves with hard legal deadlines: FMLA, state equivalents (CA CFRA, NY PFL), USERRA, and ADA leave as an accommodation. Fires decision-point alerts before a deadline is missed. | Weekly (Monday) |
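
A weekly check has to look further ahead than one week, or a deadline could first surface with almost no time left to act. A minimal sketch of that look-ahead follows; `LeaveDeadline`, `due_alerts`, the 7-day lead time, and the sample dates are assumptions, and the due dates would come from research at review time rather than from code.

```python
from dataclasses import dataclass
from datetime import date, timedelta


@dataclass(frozen=True)
class LeaveDeadline:
    """Hypothetical leave-register entry."""
    leave_id: str
    regime: str    # e.g. "FMLA" or "CA CFRA"
    decision: str  # what someone has to decide
    due: date


def due_alerts(deadlines: list[LeaveDeadline], today: date,
               cadence_days: int = 7, lead_days: int = 7) -> list[LeaveDeadline]:
    """Return overdue and upcoming deadlines, soonest first (lead_days is an assumed setting)."""
    horizon = today + timedelta(days=cadence_days + lead_days)
    return sorted((d for d in deadlines if d.due <= horizon), key=lambda d: d.due)


# Placeholder register, for illustration only.
register = [
    LeaveDeadline("L-2", "CA CFRA", "placeholder decision", date(2025, 3, 14)),
    LeaveDeadline("L-3", "USERRA", "placeholder decision", date(2025, 4, 30)),
    LeaveDeadline("L-1", "FMLA", "placeholder decision", date(2025, 2, 28)),
]
monday = date(2025, 3, 3)
print([d.leave_id for d in due_alerts(register, monday)])  # ['L-1', 'L-2']
```

With a horizon of cadence plus lead time, a deadline logged well in advance first appears more than `lead_days` before it is due. Overdue items stay in the list so they can't drop out silently.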

## How it learns

Your practice profile at `~/.claude/plugins/config/claude-for-legal/employment-legal/CLAUDE.md` isn't static; it improves as you use the plugin. Skills tell you when an output relied on a default you should tune. To update the profile, re-run setup, edit the file directly, or tell a skill to record a new position.

## Notes

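- Jurisdiction awareness is the whole point. For example, when an employee is discharged, final pay is due on the last day in California but by the next regular payday in New York; the plugin researches and cites the applicable rule at review time.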
- Termination review is NOT a replacement for the conversation with HR and the manager. It's a checklist that catches the thing everyone forgot.
- Wage/hour Q&A cites the rule but flags close calls for human review. Classification decisions have consequences.
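
The final-pay contrast in the first note shows why the rule works best as an input rather than a constant. In this simplified sketch, `FinalPayRule`, `final_pay_due`, and the dates are hypothetical, and "next regular payday" is assumed to mean the first payday on or after the last day worked, which real payroll cycles may complicate.

```python
from datetime import date
from enum import Enum


class FinalPayRule(Enum):
    """Hypothetical rule shapes; which one applies is researched per review."""
    LAST_DAY = "last-day"
    NEXT_REGULAR_PAYDAY = "next-regular-payday"


def final_pay_due(rule: FinalPayRule, last_day: date, paydays: list[date]) -> date:
    """Apply a researched rule to one employee's dates."""
    if rule is FinalPayRule.LAST_DAY:
        return last_day
    # Assumption: "next" means the first payday on or after the last day worked.
    upcoming = [p for p in paydays if p >= last_day]
    if not upcoming:
        raise ValueError("payroll calendar has no payday on or after the last day")
    return min(upcoming)


# Placeholder dates, for illustration only.
last_day = date(2025, 3, 12)
paydays = [date(2025, 2, 28), date(2025, 3, 14), date(2025, 3, 28)]
print(final_pay_due(FinalPayRule.LAST_DAY, last_day, paydays))             # 2025-03-12
print(final_pay_due(FinalPayRule.NEXT_REGULAR_PAYDAY, last_day, paydays))  # 2025-03-14
```

Nothing in the sketch maps a state to a rule, so a change in the law changes the researched input, not the code.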
